---
name: edgartools-sec-data
description: How to pull SEC EDGAR data with the edgartools Python package — company lookup, filings, XBRL financial statements, and filing sections like Item 1A risk factors. Use whenever a task involves SEC filings, 10-K/10-Q data, or company financials.
---

# edgartools: SEC EDGAR data access

`edgartools` is the desk's standard way to read SEC data. It is preinstalled in your environment. Work in Python (a script or `python -c`), not by fetching sec.gov pages by hand.

## Always set your identity first

The SEC requires automated requests to carry a contact identity (a name and an email address). Set it at the start of every session, before any other call:

```python
from edgar import set_identity
set_identity("Research Desk workshop attendee@example.com")  # use the EDGAR_IDENTITY value you were given
```

Equivalently, export the `EDGAR_IDENTITY` environment variable before starting Python.
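
A missing identity is easier to diagnose up front than from a rejected request. A minimal sketch of a fail-fast check, assuming a usable identity contains an email-shaped token; `resolve_identity` is a hypothetical helper, not part of `edgartools`:

```python
import os
import re


def resolve_identity(env=None):
    """Hypothetical helper: return EDGAR_IDENTITY, or raise if it looks unusable."""
    env = os.environ if env is None else env
    value = env.get("EDGAR_IDENTITY", "").strip()
    # Assumption: a usable identity includes something shaped like an email address.
    if not re.search(r"\S+@\S+\.\S+", value):
        raise RuntimeError("EDGAR_IDENTITY is missing or has no contact email")
    return value


# An explicit mapping keeps this demo independent of the real environment.
identity = resolve_identity({"EDGAR_IDENTITY": "Research Desk workshop attendee@example.com"})
print(identity)
```

In a session, `set_identity(resolve_identity())` would read the real environment.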

## Companies and filings

```python
from edgar import Company

company = Company("NVDA")              # by ticker (or CIK)
print(company.name, company.cik, company.industry)

filings = company.get_filings(form="10-K")   # also "10-Q", "8-K", "DEF 14A", ...
latest_10k = filings.latest()                # most recent of that form
latest_10q = company.get_filings(form="10-Q").latest()

print(latest_10k.form, latest_10k.filing_date, latest_10k.accession_no)
```

Pick whichever of the latest 10-K / 10-Q is more recent when asked for "the most recent filing". Foreign private issuers file 20-F instead of 10-K.
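
A minimal sketch of that choice. `FilingStub` and `most_recent` are hypothetical stand-ins and the dates are made up:

```python
from dataclasses import dataclass
from datetime import date


@dataclass
class FilingStub:
    """Hypothetical stand-in exposing the two attributes used here."""
    form: str
    filing_date: date


def most_recent(*filings):
    """Hypothetical helper: return the filing with the latest filing_date."""
    # Skip any argument passed as None.
    candidates = [f for f in filings if f is not None]
    if not candidates:
        raise LookupError("no 10-K or 10-Q found; try 20-F")
    # str() gives YYYY-MM-DD for dates and ISO strings, which sorts chronologically.
    return max(candidates, key=lambda f: str(f.filing_date))


# Made-up dates for illustration only.
annual = FilingStub("10-K", date(2024, 2, 1))
quarterly = FilingStub("10-Q", date(2024, 5, 1))
chosen = most_recent(annual, quarterly)
print(chosen.form)  # 10-Q
```

With live objects, the call would be `most_recent(latest_10k, latest_10q)`.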

## Reading the filing

```python
filing = latest_10k
tenk = filing.obj()        # rich object for 10-K/10-Q: sections, financials

# Sections by 10-K item number. A 10-Q numbers items within parts:
# MD&A is Part I, Item 2 and Risk Factors is Part II, Item 1A.
risk_factors = tenk["Item 1A"]      # Risk Factors text
mda = tenk["Item 7"]                # Management's Discussion & Analysis
business = tenk["Item 1"]

# Plain text of the whole filing if you need to search it
text = filing.text()
```

Sections are long, so quote only the passages you need rather than pasting whole sections into your reply.
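
One way to pull only the relevant passages is a keyword-in-context search. A minimal sketch, assuming the section is a plain string; `excerpts`, its `width` and `limit` defaults, and the sample text are all hypothetical:

```python
import re


def excerpts(text, term, width=200, limit=5):
    """Hypothetical helper: return short windows of text around matches of term."""
    results = []
    window_end = -1
    for match in re.finditer(re.escape(term), text, flags=re.IGNORECASE):
        if match.start() < window_end:
            continue  # this match starts inside the previous window
        start = max(0, match.start() - width)
        window_end = min(len(text), match.end() + width)
        # Collapse newlines and runs of spaces left over from the filing layout.
        results.append(" ".join(text[start:window_end].split()))
        if len(results) == limit:
            break
    return results


# Made-up sample text standing in for a section such as risk_factors.
sample = "Demand may fall. Export controls could limit sales. New export controls may follow."
snippets = excerpts(sample, "export controls", width=10)
for snippet in snippets:
    print(snippet)
```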

## Financial statements (XBRL)

```python
financials = tenk.financials          # also: company.get_financials() for the latest annual figures

income = financials.income_statement()
balance = financials.balance_sheet()
cashflow = financials.cashflow_statement()
```

These return tabular objects (pandas-friendly). Typical fields: total revenue, gross profit, operating income, net income, cash and equivalents, total debt, inventory, R&D expense. The same statement usually carries the prior period's column — use it for year-over-year comparisons instead of fetching another filing.
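
Once you have the current and prior values for a line item, the year-over-year change is `(current - prior) / abs(prior)`. A minimal sketch with made-up numbers; `yoy_change` is a hypothetical helper:

```python
def yoy_change(current, prior):
    """Hypothetical helper: fractional change, or None when it is undefined."""
    # Pass None for a value you could not find.
    if current is None or prior is None or prior == 0:
        return None
    # abs() keeps the sign meaningful when the prior period was a loss.
    return (current - prior) / abs(prior)


# Made-up (current, prior) pairs in raw USD.
rows = {
    "Revenue": (1_200_000_000, 1_000_000_000),
    "Net income": (50_000_000, -100_000_000),
    "R&D expense": (80_000_000, None),
}
for label, (current, prior) in rows.items():
    change = yoy_change(current, prior)
    print(label, "n/a" if change is None else f"{change:+.1%}")
# Revenue +20.0%
# Net income +150.0%
# R&D expense n/a
```

When the sign flips (loss to profit), report both values as well, since the percentage alone is hard to interpret.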

## Segment and geographic revenue

Consolidated revenue hides the story; the segment note is where concentration and regional shifts show up. Segment data lives in the financial-statement notes (ASC 280), not the primary statements:

```python
# The segment/geography breakdown is a note, not a primary statement.
# Search the filing text for the segment note and read the tables around it.
text = filing.text()
for marker in ["Segment Information", "revenue by geographic", "Disaggregation of Revenue"]:
    idx = text.find(marker)
    if idx != -1:
        print(text[idx : idx + 3000])   # the note's tables follow the heading
        break
```

Report segment and geographic revenue alongside the consolidated figure. Call out any region or segment that moved more than ~20% year over year in either direction, and any customer-concentration disclosure (usually phrased "one customer accounted for X% of revenue").
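
Both checks can be sketched in a few lines. `flag_movers` and `concentration_sentences` are hypothetical helpers and the figures are made up; the sketch assumes you have already read the segment table into dicts, and the regex covers only the "accounted for X%" phrasing:

```python
import re


def flag_movers(current, prior, threshold=0.20):
    """Hypothetical helper: segments whose absolute YoY change exceeds threshold."""
    movers = {}
    for name, value in current.items():
        base = prior.get(name)
        if not base:
            continue  # no comparable prior value (new, renamed, or zero)
        change = (value - base) / abs(base)
        if abs(change) > threshold:
            movers[name] = change
    return movers


def concentration_sentences(text):
    """Hypothetical helper: sentences shaped like 'customer ... accounted for N%'."""
    # Naive sentence split; abbreviations such as "Inc." will break sentences early.
    sentences = re.split(r"(?<=[.!?])\s+", " ".join(text.split()))
    pattern = re.compile(r"\bcustomers?\b.*\baccounted for\b.*\d%", re.IGNORECASE)
    return [s for s in sentences if pattern.search(s)]


# Made-up segment revenue (USD millions) and note text.
this_year = {"Region A": 130, "Region B": 95, "Region C": 70, "Region D": 10}
last_year = {"Region A": 100, "Region B": 100, "Region C": 100}
note = "Revenue grew 8%. One customer accounted for 13.5% of revenue. Margins held."

movers = flag_movers(this_year, last_year)
print(sorted(movers))                 # ['Region A', 'Region C']
print(concentration_sentences(note))  # ['One customer accounted for 13.5% of revenue.']
```

Segments with no prior value (here `Region D`) are skipped, so mention them separately.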

## Useful patterns

- **Year-over-year risk-factor diff:** pull Item 1A from this year's and last year's 10-K (`company.get_filings(form="10-K")` is sorted; take the first two) and compare.
- **Insider activity:** `company.get_filings(form="4")` lists Form 4 insider transaction filings.
- **Be defensive:** the API surface evolves. If an attribute or method isn't there, inspect it (`dir(obj)`, `help(obj)`) or fall back to `filing.text()` and targeted searching, and note the fallback in your output.
- **Be polite to EDGAR:** keep requests to what you need; everything is cached within the session by the library.
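
The risk-factor diff and the defensive fallback can be combined. A minimal sketch using a sentence-level `difflib` comparison; `get_section` and `sentence_diff` are hypothetical helpers, and plain dicts with made-up text stand in for `filing.obj()` results:

```python
import difflib
import re


def get_section(report, item, fallback):
    """Hypothetical helper: return (text, used_fallback) for one item."""
    try:
        section = report[item]
    except Exception:
        section = None
    if section:
        return str(section), False
    return fallback(), True  # e.g. fallback=filing.text


def sentence_diff(old, new):
    """Hypothetical helper: return (added, removed) sentence lists."""
    def split(text):
        # Normalize whitespace, then split naively on sentence-ending punctuation.
        return [s for s in re.split(r"(?<=[.!?])\s+", " ".join(text.split())) if s]

    a, b = split(old), split(new)
    added, removed = [], []
    matcher = difflib.SequenceMatcher(None, a, b, autojunk=False)
    for tag, i1, i2, j1, j2 in matcher.get_opcodes():
        if tag in ("delete", "replace"):
            removed.extend(a[i1:i2])
        if tag in ("insert", "replace"):
            added.extend(b[j1:j2])
    return added, removed


# Made-up Item 1A text for two consecutive years.
prior_10k = {"Item 1A": "Demand may fall. Supply is tight."}
current_10k = {"Item 1A": "Demand may fall. Export rules may tighten."}

old, _ = get_section(prior_10k, "Item 1A", lambda: "")
new, used_fallback = get_section(current_10k, "Item 1A", lambda: "")
added, removed = sentence_diff(old, new)
print(added)    # ['Export rules may tighten.']
print(removed)  # ['Supply is tight.']
```

A lightly reworded sentence appears once in each list. If either call falls back to the full text, narrow it to Item 1A before diffing and note the fallback in your output.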

## Units and reporting hygiene

- Statement values are typically raw USD; convert them to millions when reporting (`value / 1e6`) and label the unit. Leave per-share amounts such as EPS unscaled.
- Always state which filing (form, fiscal period, filing date) a number came from.
- If a figure is missing or ambiguous in XBRL, say so rather than estimating.
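
The rules above can be folded into one formatter. A minimal sketch for aggregate USD amounts; `format_millions`, its output wording, and the sample values are hypothetical, and it assumes a missing figure is passed as `None`:

```python
def format_millions(label, value, form, period, filed):
    """Hypothetical helper: render a raw USD value in millions with its source."""
    source = f"{form}, {period}, filed {filed}"
    if value is None:
        # State the gap instead of estimating.
        return f"{label}: not found in XBRL ({source})"
    return f"{label}: {value / 1e6:,.1f} million USD ({source})"


# Made-up value and filing details.
line = format_millions("Revenue", 1_234_567_890, "10-K", "FY2023", "2024-02-01")
print(line)  # Revenue: 1,234.6 million USD (10-K, FY2023, filed 2024-02-01)
```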
